# Context7

[Context7](https://context7.com) addresses two common problems with AI coding assistants: outdated training data and hallucinated APIs. Instead of leaving the assistant to rely on stale knowledge, Context7 fetches current documentation and code examples directly from source repositories.

This plugin connects Claude Code to Context7's hosted remote MCP server (`https://mcp.context7.com/mcp`), so it does not require a local install of Node.js, npm, or npx.

## Available Tools

- **`resolve-library-id`**: searches for libraries and returns Context7-compatible library IDs (e.g. `/vercel/next.js`) along with the available versions.
- **`query-docs`**: fetches documentation for a specific library, ranked by relevance to your question.

## API Key (optional)

Without an API key, the plugin connects anonymously and is subject to the shared anonymous rate limits. To use your own plan instead, create an API key in the [Context7 dashboard](https://context7.com/dashboard) and export it as an environment variable before launching Claude Code:

```bash
# e.g. in ~/.zshrc or ~/.bashrc
export CONTEXT7_API_KEY="your-api-key"
```

The plugin's MCP server configuration picks up `CONTEXT7_API_KEY` automatically. Restart Claude Code after setting it, then verify usage in the [dashboard](https://context7.com/dashboard).
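
If no usage shows up, it may help to confirm that the key is actually exported in the shell you launch Claude Code from. A minimal sketch of that check follows; `context7_mode` is a hypothetical helper, not part of the plugin.

```bash
# Hypothetical helper: report whether child processes can see the key,
# without printing the key itself.
context7_mode() {
  # printenv runs as a child process, so it only sees exported variables.
  if [ -n "$(printenv CONTEXT7_API_KEY)" ]; then
    echo "api-key"
  else
    echo "anonymous"
  fi
}

context7_mode
```

Using `printenv` rather than `$CONTEXT7_API_KEY` catches the case where the variable was assigned without `export` and so would not be inherited by Claude Code.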

## Usage

The plugin fetches documentation automatically when you ask about a library, for example:

- "How do I set up authentication in Next.js 15?"
- "Show me React Server Components examples"
- "What's the Prisma syntax for relations?"

To get documentation for a specific version, include the version in the library ID (e.g. `/vercel/next.js/v15.1.8`). The `resolve-library-id` tool returns available versions, so you can pick the one that matches your project.
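
One way to think about that choice is sketched below: use the versioned ID when your project's version is in the returned list, and fall back to the plain ID otherwise. The `versioned_id` helper and the fallback are illustrative assumptions, the `<id>/<version>` layout is inferred from the example ID, and the version lists are placeholders rather than real tool output.

```bash
# Hypothetical helper: print "<id>/<version>" if the wanted version is listed,
# otherwise print the unversioned ID.
# Usage: versioned_id <library-id> <wanted-version> <available-version>...
versioned_id() {
  local base="$1" wanted="$2" v
  shift 2
  for v in "$@"; do
    if [ "$v" = "$wanted" ]; then
      echo "$base/$v"
      return 0
    fi
  done
  echo "$base"
}

# The trailing versions are placeholders for what resolve-library-id returns.
versioned_id /vercel/next.js v15.1.8 v14.0.0 v15.1.8   # /vercel/next.js/v15.1.8
versioned_id /vercel/next.js v13.0.0 v14.0.0 v15.1.8   # /vercel/next.js
```

Checking against the returned list avoids requesting an ID for a version that Context7 did not report as available.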

---

Maintained by [Upstash](https://upstash.com). Source and full plugin (with skills, agents, and commands): [upstash/context7](https://github.com/upstash/context7).
